# Champion Kit plugin for Claude Code

Commands and routines for Claude Code champions. Claude does the prep on your real repo, and you stay in charge of what gets used.

It builds on the public [Claude Code champion kit](https://code.claude.com/docs/en/champion-kit) and adds its own plays and steps of AI adoption, which aren't part of the Claude Code docs. Run any command below, or ask in your own words and Claude picks the right one.

## Install

This plugin is listed in the `claude-plugins-official` marketplace.

### Claude desktop app

1. In the desktop app, open the **Code** tab and start a local session.
2. Click **+** next to the prompt box and select **Add plugins**. If the menu shows **Plugins**, select it, then **Browse plugins**.
3. Find `champion-kit`, select it, and choose a scope. Your user account is the usual choice.
4. Type `/champion-kit:` in the prompt box to see the commands.

### Terminal

```bash
claude plugin install champion-kit@claude-plugins-official
```

You can also run `/plugin install champion-kit@claude-plugins-official` in a session, or browse for the plugin in `/plugin > Discover`. After installing, start a new session and type `/champion-kit:` to see the commands. To try a local copy without installing, run `claude --plugin-dir ./champion-kit`.
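If you try local copies often, a small wrapper can catch a wrong path and start the session in Manual mode (`default`). This is a minimal sketch: `try_champion_kit` is a hypothetical name, and it assumes your version of the CLI accepts `--permission-mode default`.

```bash
# try_champion_kit is a hypothetical helper, not part of the plugin.
try_champion_kit() {
  dir=${1:-./champion-kit}

  # Stop early if the local copy isn't where we expect it.
  if [ ! -d "$dir" ]; then
    echo "No plugin folder at $dir" >&2
    return 1
  fi

  # Assumption: --permission-mode default selects Manual mode.
  claude --plugin-dir "$dir" --permission-mode default
}
```

Run `try_champion_kit` from the folder that holds `champion-kit`, or pass another path as the first argument.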

## Commands

Type a command with nothing after it, such as `/champion-kit:hackathon`. It says in one line what it will make, looks at your repo for sensible defaults, and then asks a few questions one at a time. Where there are a few clear choices, you pick from a short list. Say "go" to take the defaults. Even then, the command waits for your explicit yes before it reads your git history, issues, chat, or session transcripts, creates a calendar event, or writes any file. If you already know some answers, add them after the command, and it asks only for what's missing.
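The two ways to call a command, bare or with answers added, can be sketched from the terminal. This assumes `claude` accepts a slash command as its opening prompt. `champion` is a hypothetical helper name, and the sample answers are made up.

```bash
# champion is a hypothetical helper, not part of the plugin.
# Assumption: a slash command works as the opening prompt.
champion() {
  cmd=$1
  shift
  if [ "$#" -eq 0 ]; then
    # Bare command: it asks its questions one at a time.
    claude "/champion-kit:$cmd"
  else
    # Answers after the command: it asks only for what's missing.
    claude "/champion-kit:$cmd $*"
  fi
}
```

For example, `champion hackathon` runs the bare command, and `champion hackathon half day, from our backlog` passes two sample answers up front.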

### Run a play

| Command | What it does |
| - | - |
| `/champion-kit:hackathon` | Plans a hack day from your real backlog, or as open-ended creative play with starter ideas |
| `/champion-kit:office-hours` | Sets up office hours, puts them on your calendar if your connector allows and you approve, builds the agenda, and writes up the answers |
| `/champion-kit:patterns` | Finds recurring patterns worth turning into rules or skills, and good practices worth spreading |

### Bring people along

| Command | What it does |
| - | - |
| `/champion-kit:climb` | Works out which step of AI adoption you, a teammate, or your team is on, and what to try next |
| `/champion-kit:faq` | Turns repeat questions into an answer the team can find |

### Measure

| Command | What it does |
| - | - |
| `/champion-kit:maturity` | Scores your org on the steps of AI adoption with evidence, and writes a polished, shareable HTML report |

### Routines

`/champion-kit:routines` gives you ready-to-paste `/schedule` lines for a weekly patterns digest, a monthly stale-guidance check, a weekly question digest, a quarterly maturity check, and a monthly draft update for your lead. Scheduled tasks are in research preview.

### Agent

`repo-scout` is a helper agent that does the reading for `maturity`, `patterns`, `hackathon`, `climb`, and `faq`. It can only read files: it has no shell and no file-editing tools. It reads only the repo and the files you approved, such as a git history export or transcripts you chose to share, and reports only counts, citations, and words from fixed lists. The calling command drops the whole report if any value isn't in a safe form, never runs those values as commands, and shows you each finding to confirm before it's used.
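The all-or-nothing check on a report can be sketched as an allowlist filter. This is an illustration, not the plugin's own check: `filter_report`, the `kind=value` line format, and the word list are the sketch's own.

```bash
# filter_report is a hypothetical helper. It reads a report on stdin and
# prints it only if every line is in a safe form.
filter_report() {
  report=$(cat)

  # Safe forms: a count of at most 6 digits, a path citation, or a fixed-list word.
  safe='^(count=[0-9]{1,6}|cite=[A-Za-z0-9._-]+(/[A-Za-z0-9._-]+)*|word=(ci|docs|tests))$'

  # Count the lines that don't match. Values are only matched, never run.
  bad=$(printf '%s\n' "$report" | LC_ALL=C grep -Evc "$safe" || true)

  # Anything other than zero bad lines drops the whole report.
  if [ "$bad" != 0 ]; then
    echo "Unsafe value found, dropping the whole report" >&2
    return 1
  fi
  printf '%s\n' "$report"
}

# Every line is safe, so the report is printed unchanged.
printf 'count=12\ncite=src/app.ts\nword=tests\n' | filter_report

# One line is unsafe, so none of the report's lines are printed.
printf 'count=12\nword=$(whoami)\n' | filter_report || echo "report dropped"
```

Dropping the whole report is stricter than skipping the bad line.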

## What it will and won't do

- It reads your repo and asks you questions. It adds no hooks and no MCP servers. Some commands can read through tools you already have, such as `git`, the `gh` CLI, or your connectors, and those commands are written to ask first. Exports go to a new temp folder outside the repo, and each command deletes the files it made there when it's done.
- Its instructions say never to send a message to anyone. Notes and invites are drafts for you to edit and send. The one exception is the office hours calendar event: it's created only with your own calendar connector, only after you approve the exact event, and only with the people you name. Scheduled tasks run unattended in the cloud, so each `/schedule` line limits what the task reports, rules out edits, and tells the session not to call connectors. Keep that wording, and remove every connector you can when you paste a line.
- Run it in Manual mode (`default`) or accept-edits mode. In those modes, Claude Code asks before `repo-scout` or any other tool reads a file outside your working directories, such as `~/.ssh`. Auto mode and bypass-permissions mode can skip that prompt, so don't use them with this plugin.
- Its instructions say to ask before writing a file, such as a `CLAUDE.md` line, a skill, or `ai-maturity-report.html`. In auto mode or accept-edits mode, Claude Code itself won't stop that write, so use Manual mode if you want a prompt for every write.
- It never ranks people. The maturity report covers teams. `/champion-kit:climb` helps one person pick a next step, and that stays between the two of you.
- Security and data questions go to whoever owns them in your org.
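The export pattern from the first point (ask first, write to a new temp folder, delete what was made) can be sketched in shell. This is a minimal sketch, not the plugin's own code: `count_recent_commits`, `history.txt`, and the 90-day window are hypothetical, and it assumes your temp directory is outside the repo.

```bash
# count_recent_commits is a hypothetical helper. The body runs in a
# subshell, so the EXIT trap fires as soon as the function finishes.
count_recent_commits() (
  repo=${1:-.}

  # Ask first, and read nothing without an explicit yes.
  printf 'Export git history from %s? [y/N] ' "$repo" >&2
  read -r answer
  [ "$answer" = y ] || exit 1

  # Assumption: mktemp creates the folder outside the repo.
  tmp=$(mktemp -d) || exit 1

  # Delete only the file made here, then the now-empty folder.
  trap 'rm -f "$tmp/history.txt"; rmdir "$tmp"' EXIT

  # One line per commit; the 90-day window is an arbitrary example.
  git -C "$repo" log --since='90 days ago' --pretty='%h %s' > "$tmp/history.txt" || exit 1

  # Print a count rather than the exported text.
  wc -l < "$tmp/history.txt" | tr -d ' '
)
```

Using `rm -f` on the named file plus `rmdir`, rather than `rm -rf`, means the cleanup can't remove anything the function didn't create.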

## Learn more

- [Champion kit](https://code.claude.com/docs/en/champion-kit)
- [Communications kit](https://code.claude.com/docs/en/communications-kit), for admins and leads
- [Plugins](https://code.claude.com/docs/en/plugins)
- [Scheduled tasks](https://code.claude.com/docs/en/routines)
